<!-- Copyright 2026 Anthropic PBC -->
<!-- SPDX-License-Identifier: Apache-2.0 -->

# How We Claude Code

> **Workshop sample.** Not maintained and not accepting contributions.

A three-phase walkthrough of an AI-assisted product development workflow: an
open-ended idea becomes a written spec, the spec becomes a set of design
explorations, and a runnable React app shows how components can be made
verifiable at runtime.

Phases 1 and 2 ship as **prompts only** (`PROMPT.MD` in each folder). Run
them yourself to reproduce the spec and design explorations. Phase 3 ships as
a fully built, runnable app.

## Phases

| Phase | What it is |
|---|---|
| [`phase-1-exploration/`](phase-1-exploration) | An interview-driven brainstorm that produces a product spec for a no-account, link-based bill-splitting app. |
| [`phase-2-planning/`](phase-2-planning) | Four divergent visual design directions for the spec, each rendered as static HTML mockups for side-by-side comparison. |
| [`phase-3-verify/`](phase-3-verify) | A separate Vite + React todo app demonstrating a **verifiable component architecture**: every unit declares fixtures, invariants, and a machine-readable DOM contract that an agent (or CI) can observe at runtime. |
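
To make the phase 3 idea concrete, here is a minimal sketch of a unit that
declares fixtures, invariants, and a DOM contract. It is not the code in
`phase-3-verify/`. The names `SketchUnit`, `todoList`, `readContract`, and
`verify` are hypothetical, the `data-verify-*` attribute convention is the one
phase 3 uses, and a plain HTML string stands in for a rendered React component.

```typescript
// Hypothetical sketch: the data-verify-* convention comes from phase 3, but
// the types and helpers here are not the phase 3 API.
type Contract = Record<string, string>;

interface SketchUnit<P> {
  name: string;
  fixtures: Record<string, P>; // named inputs to render the unit with
  render: (props: P) => string; // HTML string standing in for React output
  invariants: Record<string, (contract: Contract, props: P) => boolean>;
}

type Todo = { text: string; done: boolean };

const todoList: SketchUnit<Todo[]> = {
  name: "TodoList",
  fixtures: {
    empty: [],
    mixed: [
      { text: "Buy milk", done: true },
      { text: "Walk dog", done: false },
    ],
  },
  // The DOM contract: state is exposed as data-verify-* attributes.
  render: (todos) => {
    const done = todos.filter((t) => t.done).length;
    return `<ul data-verify-total="${todos.length}" data-verify-done="${done}"></ul>`;
  },
  invariants: {
    "total matches fixture": (c, todos) => Number(c.total) === todos.length,
    "done never exceeds total": (c) => Number(c.done) <= Number(c.total),
  },
};

// Collect data-verify-* attributes from the markup. A regex is enough for
// this single-element example; a real observer would query the live DOM.
function readContract(html: string): Contract {
  const contract: Contract = {};
  const pattern = /data-verify-([a-z]+)="([^"]*)"/g;
  let match: RegExpExecArray | null;
  while ((match = pattern.exec(html)) !== null) {
    contract[match[1]] = match[2];
  }
  return contract;
}

// Check every invariant against every fixture and return the failing pairs.
function verify<P>(unit: SketchUnit<P>): string[] {
  const failures: string[] = [];
  for (const fixture of Object.keys(unit.fixtures)) {
    const props = unit.fixtures[fixture];
    const contract = readContract(unit.render(props));
    for (const invariant of Object.keys(unit.invariants)) {
      if (!unit.invariants[invariant](contract, props)) {
        failures.push(`${unit.name} / ${fixture} / ${invariant}`);
      }
    }
  }
  return failures;
}

const mixedContract = readContract(todoList.render(todoList.fixtures.mixed));
console.log(JSON.stringify(mixedContract)); // {"total":"2","done":"1"}
console.log(verify(todoList).length); // 0
```

In this sketch the invariants read rendered attributes rather than component
internals, so any observer that can see the markup (an agent or a CI job) could
run the same checks.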

## Running phase 3

Requires [Bun](https://bun.sh). From this directory:

```sh
cd phase-3-verify
bun install          # install dependencies
bun run dev          # app on http://localhost:5199, dashboard at /verify
bun run verify       # run the verification matrix headlessly
bun run typecheck    # type-check the project
```

See [`phase-3-verify/README.md`](phase-3-verify/README.md) for the full design
write-up, and [`phase-3-verify/docs/verification.html`](phase-3-verify/docs/verification.html)
for an in-depth tour of how the verification system works.
